# How to add skills support to your agent
Source: https://agentskills.io/client-implementation/adding-skills-support

A guide for adding Agent Skills support to an AI agent or development tool.

This guide covers the full lifecycle: discovering skills, telling the model about them, loading their content into context, and keeping that content effective over time.

The core integration is the same regardless of your agent's architecture. The implementation details vary based on two factors:

* **Where do skills live?** A locally running agent can scan the user's filesystem for skill directories. A cloud-hosted or sandboxed agent needs an alternative discovery mechanism, such as an API, a remote registry, or bundled assets.
* **How does the model access skill content?** If the model has file-reading capabilities, it can read `SKILL.md` files directly. Otherwise, you'll provide a dedicated tool or inject skill content into the prompt programmatically.

The guide notes where these differences matter. You don't need to support every scenario; follow the path that fits your agent.

**Prerequisites**: Familiarity with the [Agent Skills specification](/specification), which defines the `SKILL.md` file format, frontmatter fields, and directory conventions.

## The core principle: progressive disclosure

Every skills-compatible agent follows the same three-tier loading strategy:

| Tier | What's loaded | When | Token cost |
| - | - | - | - |
| 1. Catalog | Name + description | Session start | \~50-100 tokens per skill |
| 2. Instructions | Full `SKILL.md` body | When the skill is activated | \<5000 tokens (recommended) |
| 3. Resources | Scripts, references, assets | When the instructions reference them | Varies |

The model sees the catalog from the start, so it knows what skills are available. When it decides a skill is relevant, it loads the full instructions. If those instructions reference supporting files, the model loads them individually as needed.

This keeps the base context small while giving the model access to specialized knowledge on demand. An agent with 20 installed skills doesn't pay the token cost of 20 full instruction sets upfront. It pays for 20 catalog entries, plus the full instructions of only those skills a given conversation actually uses.
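
To put rough numbers on this, the sketch below compares eager loading with progressive disclosure. It assumes every skill sits at the upper bounds from the table (100 catalog tokens, 5000 body tokens), ignores tier 3, and uses a hypothetical `context_cost` helper and an assumed count of two activated skills.

```python
def context_cost(installed, activated, catalog_tokens=100, body_tokens=5000):
    """Return (eager, progressive) token estimates for tiers 1 and 2."""
    # Assumption: every skill hits the upper bounds from the tier table.
    eager = installed * body_tokens  # every SKILL.md body loaded at startup
    # Progressive: a catalog entry per skill, plus bodies of activated skills.
    progressive = installed * catalog_tokens + activated * body_tokens
    return eager, progressive


# Assumed scenario: 20 installed skills, 2 of them activated.
print(context_cost(installed=20, activated=2))  # (100000, 12000)
```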

## Step 1: Discover skills

At session startup, find all available skills and load their metadata.

### Where to scan

Which directories you scan depends on your agent's environment. Most locally running agents scan at least two scopes:

* **Project-level** (relative to the working directory): Skills specific to a project or repository.
* **User-level** (relative to the home directory): Skills available across all projects for a given user.

Other scopes are possible too, such as organization-wide skills deployed by an admin or skills bundled with the agent itself. The right set of scopes depends on your agent's deployment model.

Within each scope, consider scanning both a **client-specific directory** and the **`.agents/skills/` convention**:

| Scope | Path | Purpose |
| - | - | - |
| Project | `<project>/.<your-client>/skills/` | Your client's native location |
| Project | `<project>/.agents/skills/` | Cross-client interoperability |
| User | `~/.<your-client>/skills/` | Your client's native location |
| User | `~/.agents/skills/` | Cross-client interoperability |

The `.agents/skills/` paths have become a widely adopted convention for cross-client skill sharing. The Agent Skills specification does not mandate where skill directories live (it only defines what goes inside them), but scanning `.agents/skills/` makes skills that other clients install there visible to yours, and vice versa.
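
A minimal sketch of building the four scan paths from the table. The `skill_roots` name, the `(scope, path)` pair format, and the `my-agent` client name are illustrative assumptions.

```python
from pathlib import Path


def skill_roots(project: Path, home: Path, client: str) -> list[tuple[str, Path]]:
    """Return (scope, directory) pairs to scan, project scope first."""
    roots = []
    for scope, base in (("project", project), ("user", home)):
        roots.append((scope, base / f".{client}" / "skills"))  # native location
        roots.append((scope, base / ".agents" / "skills"))  # cross-client location
    return roots


# "my-agent" is a hypothetical client name; keep only directories that exist.
existing = [
    (scope, path)
    for scope, path in skill_roots(Path.cwd(), Path.home(), "my-agent")
    if path.is_dir()
]
```

Tagging each path with its scope up front makes precedence and trust rules easier to apply later.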

> [!NOTE]
>
> Some implementations also scan `.claude/skills/` (both project-level and user-level) for compatibility, since many existing skills are installed there. Other locations include ancestor directories up to the git root (useful for monorepos), [XDG](https://specifications.freedesktop.org/basedir-spec/latest/) config directories, and user-configured paths.

### What to scan for

Within each skills directory, look for **subdirectories containing a file named exactly `SKILL.md`**:

```
~/.agents/skills/
├── pdf-processing/
│   ├── SKILL.md          ← discovered
│   └── scripts/
│       └── extract.py
├── data-analysis/
│   └── SKILL.md          ← discovered
└── README.md             ← ignored (not a skill directory)
```

Practical scanning rules:

* Skip directories that won't contain skills, such as `.git/` and `node_modules/`
* Optionally respect `.gitignore` to avoid scanning build artifacts
* Set reasonable bounds (e.g., max depth of 4-6 levels, max 2000 directories) to prevent runaway scanning in large directory trees
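
These rules can be sketched as a bounded breadth-first walk. The `find_skill_files` name is hypothetical, `.gitignore` handling is omitted, and the sketch assumes skills do not nest inside other skills.

```python
import os
from collections import deque
from pathlib import Path

SKIP_DIRS = {".git", "node_modules"}


def find_skill_files(root: Path, max_depth: int = 4, max_dirs: int = 2000) -> list[Path]:
    """Return SKILL.md paths found in subdirectories of root."""
    found = []
    queue = deque([(root, 0)])
    visited = 0
    while queue and visited < max_dirs:
        directory, depth = queue.popleft()
        visited += 1
        try:
            entries = sorted(os.scandir(directory), key=lambda e: e.name)
        except OSError:
            continue  # missing or unreadable directory
        # Compare listed names so "skill.md" is rejected even on
        # case-insensitive filesystems. The root itself is not a skill.
        if depth > 0 and any(e.name == "SKILL.md" and e.is_file() for e in entries):
            found.append(directory / "SKILL.md")
            continue  # assumption: skills do not nest inside other skills
        if depth < max_depth:
            for entry in entries:
                if entry.is_dir() and entry.name not in SKIP_DIRS:
                    queue.append((Path(entry.path), depth + 1))
    return found
```

Sorting entries keeps discovery order deterministic, and the depth and directory caps also bound symlink cycles.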

### Handling name collisions

When two skills share the same `name`, apply a deterministic precedence rule.

Existing implementations share one convention: **project-level skills override user-level skills.**

Within the same scope (e.g., two skills named `code-review` found under both `<project>/.agents/skills/` and `<project>/.<your-client>/skills/`), either first-found or last-found is acceptable; pick one and apply it consistently. Log a warning when a collision occurs so the user knows a skill was shadowed.
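
One way to apply these rules, assuming each candidate is a dict with hypothetical `name`, `scope`, and `location` keys and choosing first-found within a scope:

```python
import logging

logger = logging.getLogger("skills")

# Lower rank wins: project-level skills override user-level skills.
SCOPE_RANK = {"project": 0, "user": 1}


def resolve_collisions(candidates: list[dict]) -> dict[str, dict]:
    """Map each name to one winning skill and log every shadowed one."""
    winners: dict[str, dict] = {}
    # sorted() is stable, so discovery order is preserved within a scope
    # and the first-found skill wins (an assumed choice; last-found also works).
    for skill in sorted(candidates, key=lambda s: SCOPE_RANK[s["scope"]]):
        current = winners.get(skill["name"])
        if current is None:
            winners[skill["name"]] = skill
        else:
            logger.warning(
                "Skill %r at %s is shadowed by %s",
                skill["name"], skill["location"], current["location"],
            )
    return winners
```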

### Trust considerations

Project-level skills come from the repository being worked on, which may be untrusted (e.g., a freshly cloned open-source project). Consider loading them only if the user has marked the project folder as trusted. This prevents untrusted repositories from silently injecting instructions into the agent's context.
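
A minimal sketch of such a gate, assuming scan roots are `(scope, path)` pairs and the user's trusted folders are available as a list of paths. The function name is hypothetical, and the exact-match rule is an assumed policy.

```python
from pathlib import Path


def filter_roots_by_trust(roots, project: Path, trusted_folders):
    """Drop project-scope roots unless the project folder is trusted."""
    # Resolve both sides so symlinks and ".." segments compare equal.
    trusted = {folder.resolve() for folder in trusted_folders}
    # Assumed policy: only an exact folder match counts as trusted.
    if project.resolve() in trusted:
        return list(roots)
    return [(scope, path) for scope, path in roots if scope != "project"]
```

Filtering before the scan means files from an untrusted repository are never read as skills.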

### Cloud-hosted and sandboxed agents

If your agent runs in a container or on a remote server, it won't have access to the user's local filesystem. How you discover skills then depends on their scope:

* **Project-level skills** are often the easiest case. If the agent operates on a cloned repository (even inside a sandbox), project-level skills travel with the code and can be scanned from the repo's directory tree.
* **User-level and organization-level skills** don't exist in the sandbox. You'll need to provision them from an external source, for example by cloning a configuration repository, accepting skill URLs or packages through your agent's settings, or letting users upload skill directories through a web UI.
* **Built-in skills** can be packaged as static assets within the agent's deployment artifact, making them available in every session without external fetching.

Once skills are available to the agent, the rest of the lifecycle (parsing, disclosure, activation) works the same way.

## Step 2: Parse `SKILL.md` files

For each discovered `SKILL.md`, extract the metadata and body content.

### Frontmatter extraction

A `SKILL.md` file has two parts: YAML frontmatter between `---` delimiters, and a markdown body after the closing delimiter. To parse:

1. Find the opening `---` at the start of the file and the closing `---` after it.
2. Parse the YAML block between them. Extract `name` and `description` (required), plus any optional fields.
3. Everything after the closing `---`, trimmed, is the skill's body content.

See the [specification](/specification) for the full set of frontmatter fields and their constraints.
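
The splitting steps can be sketched as follows. The `split_frontmatter` name is hypothetical, and the sketch assumes each delimiter sits on its own line. YAML parsing is left to your library of choice.

```python
def split_frontmatter(text: str) -> tuple[str, str]:
    """Split SKILL.md text into (yaml_block, body)."""
    lines = text.lstrip("\ufeff").splitlines()  # tolerate a leading BOM
    if not lines or lines[0].rstrip() != "---":
        raise ValueError("missing opening --- delimiter")
    # Assumption: the first later line that is exactly "---" closes the block.
    for i in range(1, len(lines)):
        if lines[i].rstrip() == "---":
            return "\n".join(lines[1:i]), "\n".join(lines[i + 1:]).strip()
    raise ValueError("missing closing --- delimiter")
```

Stopping at the first closing delimiter leaves any `---` horizontal rules in the body intact. Pass the YAML block to a parser (for example, PyYAML's `yaml.safe_load`) to extract `name` and `description`.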

### Handling malformed YAML

Skill files authored for other clients may contain technically invalid YAML that those clients' parsers happen to accept. The most common issue is an unquoted value containing a colon followed by a space:

```yaml
# Technically invalid YAML: the colon after "when" breaks parsing
description: Use this skill when: the user asks about PDFs
```

Consider a fallback that wraps such values in quotes or converts them to YAML block scalars before retrying. This improves cross-client compatibility at minimal cost.
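
A minimal sketch of the quoting fallback. Both function names are hypothetical, and it assumes the problem values are single-line, top-level fields. The parser and its error type are passed in so the sketch doesn't depend on a specific YAML library.

```python
import json
import re

# Assumption: only unindented, single-line "key: value" fields need repair.
TOP_LEVEL_FIELD = re.compile(r"^([A-Za-z][\w-]*):[ \t]+(.+)$")


def quote_colon_values(yaml_text: str) -> str:
    """Double-quote plain values that contain ': '."""
    fixed = []
    for line in yaml_text.splitlines():
        match = TOP_LEVEL_FIELD.match(line)
        if match:
            key, value = match.group(1), match.group(2).rstrip()
            # Leave quoted, flow, and block scalar values untouched.
            if ": " in value and value[0] not in "\"'[{|>":
                # json.dumps escapes quotes and backslashes in a form YAML accepts.
                line = f"{key}: {json.dumps(value, ensure_ascii=False)}"
        fixed.append(line)
    return "\n".join(fixed)


def parse_with_fallback(yaml_text, parse, error_type):
    """Parse as-is first; repair and retry only on failure."""
    try:
        return parse(yaml_text)
    except error_type:
        return parse(quote_colon_values(yaml_text))
```

With PyYAML, this could be called as `parse_with_fallback(text, yaml.safe_load, yaml.YAMLError)`. Retrying only on failure leaves valid files untouched.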

### Lenient validation

Warn on issues but still load the skill when possible:

* Name doesn't match the parent directory name → warn, load anyway
* Name exceeds 64 characters → warn, load anyway
* Description is missing or empty → skip the skill (a description is essential for disclosure), log the error
* YAML is completely unparseable → skip the skill, log the error

Record diagnostics so they can be surfaced to the user (in a debug command, log file, or UI), but don't block skill loading on cosmetic issues.
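
The four rules can be sketched as a function that returns a load decision plus diagnostics. The `validate_skill` name and message format are hypothetical. The sketch assumes the caller passes `None` when YAML parsing fails, and it treats a missing `name` as a directory mismatch.

```python
def validate_skill(meta, dir_name: str) -> tuple[bool, list[str]]:
    """Return (should_load, diagnostics) for parsed frontmatter."""
    # Assumption: meta is None (or not a mapping) when parsing failed.
    if not isinstance(meta, dict):
        return False, ["error: frontmatter could not be parsed"]
    description = meta.get("description")
    if not isinstance(description, str) or not description.strip():
        return False, ["error: description is missing or empty"]

    diagnostics = []
    name = str(meta.get("name") or "")  # a missing name becomes a mismatch
    if name != dir_name:
        diagnostics.append(f"warning: name {name!r} does not match {dir_name!r}")
    if len(name) > 64:
        diagnostics.append("warning: name exceeds 64 characters")
    return True, diagnostics
```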

> [!NOTE]
>
> The [specification](/specification) defines strict constraints on the `name` field (matching the parent directory, character set, max length). The lenient approach above deliberately relaxes these to improve compatibility with skills authored for other clients.

### What to store

At minimum, each skill record needs three fields:

| Field | Description |
| - | - |
| `name` | From frontmatter |
| `description` | From frontmatter |
| `location` | Absolute path to the `SKILL.md` file |

Store these in an in-memory map keyed by `name` for fast lookup during activation.

You can also store the **body** (the markdown content after the frontmatter) at discovery time, or read it from `location` at activation time. Storing it makes activation faster; reading it at activation time uses less memory in aggregate and picks up changes to skill files between activations.

You'll need the skill's **base directory** (the parent directory of `location`) later to resolve relative paths and enumerate bundled resources. Derive it from `location` rather than storing it separately.
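
One possible record type, assuming the read-at-activation option. The `Skill` class, its methods, and `index_by_name` are illustrative names.

```python
from dataclasses import dataclass
from pathlib import Path


@dataclass(frozen=True)
class Skill:
    name: str
    description: str
    location: Path  # absolute path to SKILL.md

    @property
    def base_dir(self) -> Path:
        """Derived from location, never stored."""
        return self.location.parent

    def read(self) -> str:
        """Read SKILL.md on demand (assumed choice) so edits are picked up."""
        return self.location.read_text(encoding="utf-8")


def index_by_name(skills: list[Skill]) -> dict[str, Skill]:
    # Assumption: name collisions were already resolved during discovery.
    return {skill.name: skill for skill in skills}
```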

## Step 3: Disclose available skills to the model

Tell the model what skills exist without loading their full content. This is [tier 1 of progressive disclosure](#the-core-principle-progressive-disclosure).

### Building the skill catalog

For each discovered skill, include `name`, `description`, and optionally `location` (the path to the `SKILL.md` file) in whatever structured format suits your stack. XML, JSON, and bulleted lists all work:

```xml
<available_skills>
  <skill>
    <name>pdf-processing</name>
    <description>Extract PDF text, fill forms, merge files. Use when handling PDFs.</description>
    <location>/home/user/.agents/skills/pdf-processing/SKILL.md</location>
  </skill>
  <skill>
    <name>data-analysis</name>
    <description>Analyze datasets, generate charts, and create summary reports.</description>
    <location>/home/user/project/.agents/skills/data-analysis/SKILL.md</location>
  </skill>
</available_skills>
```

The `location` field serves two purposes: it enables file-read activation (see [Step 4](#step-4-activate-skills)), and it gives the model a base path for resolving relative references in the skill body (like `scripts/evaluate.py`). If your dedicated activation tool provides the skill directory path in its result (see [Structured wrapping](#structured-wrapping) in Step 4), you can omit `location` from the catalog. Otherwise, include it.

Each skill adds roughly 50-100 tokens to the catalog. Even with dozens of skills installed, the catalog remains compact.
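
A minimal sketch that renders the XML catalog format shown earlier. The `render_catalog` name and `include_location` parameter are hypothetical, and skills are assumed to be dicts holding the three stored fields.

```python
from xml.sax.saxutils import escape


def render_catalog(skills: list[dict], include_location: bool = True) -> str:
    """Render skills as an <available_skills> XML block."""
    fields = ["name", "description"]
    if include_location:  # omit when the activation tool returns the directory
        fields.append("location")
    lines = ["<available_skills>"]
    for skill in skills:
        lines.append("  <skill>")
        for field in fields:
            # Escape &, <, and > so a description cannot break the markup.
            lines.append(f"    <{field}>{escape(str(skill[field]))}</{field}>")
        lines.append("  </skill>")
    lines.append("</available_skills>")
    return "\n".join(lines)
```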

### Where to place the catalog

Two approaches are common:

**System prompt section**: Add the catalog as a labeled section in the system prompt, preceded by brief instructions on how to use skills. This is the simplest approach and works with any model that has access to a file-reading tool.

**Tool description**: Embed the catalog in the description of a dedicated skill-activation tool (see [Step 4](#step-4-activate-skills)). This keeps the system prompt clean and naturally couples discovery with activation.

Both work. System prompt placement is simpler and more broadly compatible; tool description embedding is cleaner when you have a dedicated activation tool.

### Behavioral instructions

Include a short instruction block alongside the catalog telling the model how and when to use skills. The wording depends on which activation mechanism you support (see [Step 4](#step-4-activate-skills)):

**If the model activates skills by reading files:**

```
The following skills provide specialized instructions for specific tasks.
When a task matches a skill's description, use your file-read tool to load
the SKILL.md at the listed location before proceeding.
When a skill references relative paths, resolve them against the skill's
directory (the parent of SKILL.md) and use absolute paths in tool calls.
```

**If the model activates skills via a dedicated tool:**

```
The following skills provide specialized instructions for specific tasks.
When a task matches a skill's description, call the activate_skill tool
with the skill's name to load its full instructions.
```

Keep these instructions concise. They only need to tell the model that skills exist and how to load them; the skill content provides the detailed instructions once loaded.

### Filtering

Some skills should be excluded from the catalog. Common reasons:

* The user has disabled the skill in settings
* A permission system denies access to the skill
* The skill has opted out of model-driven activation (e.g., via a `disable-model-invocation` flag)

**Hide filtered skills entirely** from the catalog rather than listing them and blocking at activation time. This prevents the model from wasting turns attempting to load skills it can't use.
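
A sketch of applying these filters before the catalog is built. The `catalog_skills` function, the `disabled` set, and the `is_permitted` callback are hypothetical, and it assumes `disable-model-invocation` is stored as a boolean on the skill record.

```python
def catalog_skills(skills, disabled, is_permitted):
    """Return only the skills the model is allowed to see."""
    return [
        skill
        for skill in skills
        if skill["name"] not in disabled  # turned off in settings
        and is_permitted(skill)  # hypothetical permission check
        # Assumption: the opt-out flag is a boolean key on the record.
        and not skill.get("disable-model-invocation", False)
    ]
```

Keep the unfiltered map around as well: a skill that opts out of model-driven activation may still be available for users to activate directly.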

### When no skills are available

If no skills are discovered, omit the catalog and behavioral instructions entirely. An empty `<available_skills/>` block or a skill tool with no valid options would only confuse the model.
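
For system prompt placement, this can be a single guard. The `build_system_prompt` name is hypothetical, and the bulleted catalog format is an assumed choice.

```python
def build_system_prompt(base: str, instructions: str, skills: list[dict]) -> str:
    """Append the skills section only when there is something to list."""
    if not skills:
        return base  # no instructions, no empty catalog
    # Assumed format: one bullet per skill with its SKILL.md location.
    catalog = "\n".join(
        f"- {s['name']}: {s['description']} ({s['location']})" for s in skills
    )
    return f"{base}\n\n{instructions}\n\n{catalog}"
```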

## Step 4: Activate skills

When the model or user selects a skill, deliver the full instructions into the conversation context. This is [tier 2 of progressive disclosure](#the-core-principle-progressive-disclosure).

### Model-driven activation

Most implementations rely on the model's own judgment to activate skills rather than on harness-side trigger matching or keyword detection. The model reads the catalog (from [Step 3](#step-3-disclose-available-skills-to-the-model)), decides a skill is relevant to the current task, and loads it.

There are two implementation patterns:

**File-read activation**: The model calls its standard file-read tool with the `SKILL.md` path from the catalog and receives the file content as a tool result. This needs no special infrastructure, so it is the simplest approach when the model has file access.

**Dedicated tool activation**: Register a tool (e.g., `activate_skill`) that takes a skill name and returns the content. This is required when the model can't read files directly, and optional (but useful) even when it can. Advantages over raw file reads:

* Control what content is returned, e.g., strip or preserve YAML frontmatter (see [What the model receives](#what-the-model-receives) below)
* Wrap content in structured tags for identification during context management
* List bundled resources (e.g., `references/*`) alongside the instructions
* Enforce permissions or prompt for user consent
* Track activation for analytics

> [!TIP]
>
> If you use a dedicated activation tool, constrain the `name` parameter to the set of valid skill names (e.g., as an enum in the tool schema). This prevents the model from hallucinating nonexistent skill names. If no skills are available, don't register the tool at all.
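
A minimal sketch of such a tool definition. The parameters use JSON Schema; the outer keys (`name`, `description`, `input_schema`) follow the Claude API's tool format, and each model provider defines its own tool format. The `activation_tool` function name is hypothetical.

```python
from typing import Optional


def activation_tool(skill_names: list[str]) -> Optional[dict]:
    """Return a tool definition, or None when there is nothing to activate."""
    if not skill_names:
        return None  # caller should skip registration
    # Outer keys follow the Claude API's tool format.
    return {
        "name": "activate_skill",
        "description": "Load the full instructions for a skill.",
        "input_schema": {
            "type": "object",
            "properties": {
                # The enum restricts the argument to known skill names.
                "name": {"type": "string", "enum": sorted(skill_names)},
            },
            "required": ["name"],
            "additionalProperties": False,
        },
    }
```

Not every provider enforces the schema strictly, so the tool handler should still check the name against your skill map.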

### User-explicit activation

Users should also be able to activate skills directly, without waiting for the model to decide. The most common pattern is a **slash command or mention syntax** (`/skill-name` or `$skill-name`) that the harness intercepts. The syntax is up to you. What matters is that the harness handles the lookup and injection, so the model receives the skill content without taking an activation action itself.

An autocomplete widget that lists available skills as the user types makes this feature easier to discover.
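
A sketch of the interception step, assuming the command appears only at the start of the message. The `parse_skill_command` name is hypothetical.

```python
import re
from typing import Optional

# Assumption: "/name" or "$name" at the start, then optional free text.
COMMAND = re.compile(r"^[/$]([\w-]+)(?:\s+(.*))?$", re.DOTALL)


def parse_skill_command(message: str, known_names) -> tuple[Optional[str], str]:
    """Return (skill_name, remaining_text); skill_name is None if no match."""
    match = COMMAND.match(message.strip())
    if match and match.group(1) in known_names:
        return match.group(1), match.group(2) or ""
    # Unknown names pass through unchanged as ordinary user text.
    return None, message
```

When a name is returned, the harness injects that skill's content and forwards the remaining text as the user's request.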

### What the model receives

When a skill is activated, the model receives the skill's instructions in one of two forms:

**Full file**: The model sees the entire `SKILL.md`, including YAML frontmatter. This is the natural outcome of file-read activation, where the model reads the raw file, and it's also a valid choice for dedicated tools. The frontmatter may contain fields useful at activation time. For example, [`compatibility`](/specification#compatibility-field) notes environment requirements that could inform how the model executes the skill's instructions.

**Body only (frontmatter stripped)**: The harness parses and removes the YAML frontmatter, returning only the markdown instructions. Among existing implementations with dedicated activation tools, most take this approach — stripping the frontmatter after extracting `name` and `description` during discovery.

Both approaches work in practice.

### Structured wrapping

If you use a dedicated activation tool, consider wrapping skill content in identifying tags. For example:

```xml
<skill_content name="pdf-processing">
# PDF Processing

## When to use this skill
Use this skill when the user needs to work with PDF files...

[rest of SKILL.md body]

Skill directory: /home/user/.agents/skills/pdf-processing
Relative paths in this skill are relative to the skill directory.

<skill_resources>
  <file>scripts/extract.py</file>
  <file>scripts/merge.py</file>
  <file>references/pdf-spec-summary.md</file>
</skill_resources>
</skill_content>
```

This has practical benefits:

* The model can clearly distinguish skill instructions from other conversation content
* The harness can identify skill content during context compaction ([Step 5](#step-5-manage-skill-context-over-time))
* Bundled resources are surfaced to the model without being eagerly loaded
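
A minimal sketch that produces the wrapper format shown above. The `wrap_skill` name is hypothetical, and, as in the example, the markdown body is assumed to be inserted unescaped.

```python
from xml.sax.saxutils import escape, quoteattr


def wrap_skill(name: str, body: str, skill_dir: str, resources: list[str]) -> str:
    """Wrap a skill body in identifying tags for the activation tool result."""
    parts = [
        f"<skill_content name={quoteattr(name)}>",
        body.strip(),  # assumption: markdown is passed through unescaped
        "",
        f"Skill directory: {skill_dir}",
        "Relative paths in this skill are relative to the skill directory.",
    ]
    if resources:  # skip the block for skills that ship only a SKILL.md
        parts += ["", "<skill_resources>"]
        parts += [f"  <file>{escape(path)}</file>" for path in resources]
        parts.append("</skill_resources>")
    parts.append("</skill_content>")
    return "\n".join(parts)
```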

### Listing bundled resources

When a dedicated activation tool returns skill content, it can also enumerate supporting files (scripts, references, assets) in the skill directory, but it should **not eagerly read them**. The model loads specific files on demand with its file-read tools when the skill's instructions reference them.

For large skill directories, consider capping the listing and noting that it may be incomplete.
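
A sketch of a capped listing that collects paths without opening any file. The `list_resources` name and the default limit of 50 are assumptions.

```python
from pathlib import Path


def list_resources(skill_dir: Path, limit: int = 50) -> tuple[list[str], bool]:
    """Return (relative_paths, truncated) without reading file contents."""
    # The limit of 50 is an arbitrary assumption; tune it to your budget.
    paths = sorted(
        path.relative_to(skill_dir).as_posix()
        for path in skill_dir.rglob("*")
        if path.is_file() and path != skill_dir / "SKILL.md"
    )
    return paths[:limit], len(paths) > limit
```

When `truncated` is true, add a line to the tool result saying the listing is incomplete.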

### Permission allowlisting

If your agent has a permission system that gates file access, **allowlist skill directories** so the model can read bundled resources without triggering confirmation prompts. Otherwise, every read of a bundled script or reference file opens a permission dialog, breaking the flow for any skill that ships more than a `SKILL.md`.
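
One way to express the check, assuming it applies to reads only and that your permission system calls a predicate like the hypothetical `is_skill_read_allowed` before prompting:

```python
from pathlib import Path


def is_skill_read_allowed(requested: Path, skill_dirs) -> bool:
    """Return True if the path is inside an allowlisted skill directory."""
    # Resolve first so ".." segments and symlinks pointing elsewhere fail the check.
    target = requested.resolve()
    # Assumption: this gates reads only; other operations keep normal prompts.
    return any(target.is_relative_to(d.resolve()) for d in skill_dirs)
```

Comparing path components, rather than string prefixes, keeps a sibling like `pdf-processing-old/` from matching `pdf-processing/`. `Path.is_relative_to` requires Python 3.9 or later.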

## Step 5: Manage skill context over time

Once skill instructions are in the conversation context, keep them effective for the duration of the session.

### Protect skill content from context compaction

If your agent truncates or summarizes older messages when the context window fills up, **exempt skill content from pruning**. Skill instructions are durable behavioral guidance. If they are dropped mid-conversation, no error appears: the model keeps operating, but without the specialized instructions the skill provided.

Common approaches:

* Flag skill tool outputs as protected so the pruning algorithm skips them
* Use the [structured tags](#structured-wrapping) from Step 4 to identify skill content and preserve it during compaction
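
Both approaches can be sketched in a simple oldest-first pruner. The `Message` type, its precomputed token counts, and the drop-oldest policy are assumptions; a real harness may summarize instead.

```python
from dataclasses import dataclass


@dataclass
class Message:
    text: str
    tokens: int  # assumption: counted when the message was added
    protected: bool = False


def is_skill_content(message: Message) -> bool:
    # Match either the explicit flag or the structured wrapper tag.
    return message.protected or message.text.startswith("<skill_content")


def prune(messages: list[Message], budget: int) -> list[Message]:
    """Drop the oldest unprotected messages until the total fits the budget."""
    total = sum(m.tokens for m in messages)
    kept = []
    for index, message in enumerate(messages):
        is_latest = index == len(messages) - 1
        if total > budget and not is_latest and not is_skill_content(message):
            total -= message.tokens
            continue
        kept.append(message)
    return kept
```

The result can still exceed the budget if protected content alone is too large, so handle that case separately.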

### Deduplicate activations

Consider tracking which skills have been activated in the current session. If the model (or user) attempts to load a skill that's already in context, you can skip the re-injection to avoid the same instructions appearing multiple times in the conversation.
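
A minimal sketch, where `ActivationTracker`, the `load` callback, and the notice text are all hypothetical:

```python
from typing import Callable


class ActivationTracker:
    """Tracks skills whose instructions are currently in context."""

    def __init__(self, load: Callable[[str], str]):
        self._load = load  # hypothetical: maps a skill name to its content
        self._active: set[str] = set()

    def activate(self, name: str) -> str:
        if name in self._active:
            return f"Skill '{name}' is already loaded in this conversation."
        content = self._load(name)
        self._active.add(name)  # record only after a successful load
        return content

    def forget(self, name: str) -> None:
        """Call this if the content leaves context, so it can be reloaded."""
        self._active.discard(name)
```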

### Subagent delegation (optional)

Only some clients support this advanced pattern. Instead of injecting skill instructions into the main conversation, the harness runs the skill in a **separate subagent session**. The subagent receives the skill instructions, performs the task, and returns a summary of its work to the main conversation.

This pattern is useful when a skill's workflow is complex enough to benefit from a dedicated, focused session.
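
The data flow can be sketched as follows. The `delegate_skill` function, the `run_agent` callback (standing in for your agent loop), the role-based message format, and the summary request are all assumptions.

```python
from typing import Callable


def delegate_skill(
    skill_body: str,
    task: str,
    run_agent: Callable[[list[dict]], str],
) -> str:
    """Run a skill in a fresh session and return only its summary."""
    # The subagent starts from an empty history (assumed message format).
    session = [
        {"role": "system", "content": skill_body},
        {"role": "user", "content": f"{task}\n\nEnd with a summary of your work."},
    ]
    # run_agent is hypothetical: it loops until done and returns the final text.
    return run_agent(session)
```

Only the returned summary enters the main conversation, so the skill's instructions and intermediate tool calls stay out of its context.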